# CLAUDE.md files

Real `CLAUDE.md` files that people on the team use, one folder per file. Each comes with commentary: what the project is, which instructions earn their place, and which ones we removed and why.

Each entry follows [`_template/README.md`](../../_template/README.md). Files are scrubbed of anything project-internal before they land here, so some may differ slightly from the original.
